Claude Community Ambassadors

Build and lead the Claude community in your city. Host local events, bring builders together, and partner with Anthropic to shape the future of Claude.

What you get

The Claude Community Ambassadors program gives you everything you need to create a thriving community of builders in your city.

Grow your local community

Host meetups, workshops, and hackathons that bring builders in your city together. We provide event funding, ready-to-use content, swag, and promotion through Anthropic's channels.

Build and experiment

Stay sharp and teach from experience. Run live demos, prototype ideas, and share what you know with your community, powered by monthly API credits from Anthropic.

Shape the product

Bring your community's perspective to Anthropic’s product teams. Access pre-release features and Builders Council sessions to influence what gets built.

Connect and contribute

Join a private Slack with fellow Ambassadors and the Anthropic team to share what's working in your city and help shape how this program grows.

Our growing community

Claude Community Events are hosted globally by Claude Community Ambassadors. Meet others building with Claude, and keep thinking.

Our ambassadors

If you’re active in your community and want to go further with Anthropic's support, we encourage you to apply. No developer title required.

Community builders

You bring people together. You organize meetups, lead local groups, or maintain a visible presence on Discord, Reddit, or X.

Technical users

You have hands-on experience with Claude Code or Claude Cowork and can help others get started and go deeper.

Claude advocates

You're genuinely excited about Claude and Anthropic's mission. Helping others learn comes naturally to you, and you give honest feedback.

How it works

Ambassadors can come from any background and anywhere in the world. Multiple Ambassadors from the same city are welcome.

Complete the application. Tell us about your background, your experience, and why you want to build your local Claude Community.

We review every application. Qualified candidates are invited to a short screening call.

If you're accepted, sign our Ambassador Agreement, join the private Slack, and start planning your first event.

FAQ

Does it cost anything to participate?

No. Event sponsorship, API credits, swag, resources, and more are all provided at no cost to you.

Do I need to be a developer?

No. You should have meaningful experience with Claude Code or Claude Cowork and a track record of community involvement, but a developer title isn't required.

Do I need to live in a particular location?

No. The program is global, and we actively prioritize geographic diversity. Multiple Ambassadors can operate in the same city.

Are Ambassadors paid?

The program doesn't include direct payment. Benefits include event sponsorship, API credits, networking, swag, and recognition.

How long does membership last?

Membership is ongoing as long as you're hosting events and staying engaged. If circumstances change, you can step away and reapply when you're ready.

Can I also be an ambassador for another company?

Yes, in most cases. We ask that you not also serve as an ambassador for a company whose core business competes with Anthropic's. If you're unsure, mention it in your application and we'll follow up.

Can I share publicly that I'm an Ambassador?

Yes! We encourage you to share it on social media, your resume, and LinkedIn.

Ready to grow your city’s Claude Community?

Applications are open. If you’re a builder who brings people together, we’d love to hear from you.
